# Pitch Agent: managed-agent template

## Overview

Comps, precedents, and LBO analysis → branded pitch deck, end to end. It shares its source with the [`pitch-agent`](../../plugins/agent-plugins/pitch-agent) Cowork plugin; this directory is the Managed Agent cookbook for `POST /v1/agents`.

## Deploy

```bash
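# API key plus the CapIQ and Daloopa MCP endpoints (replace each "..." with your value)
export ANTHROPIC_API_KEY=sk-ant-...
export CAPIQ_MCP_URL=... DALOOPA_MCP_URL=...
# Run from this directory: the script path is relative to it
../../scripts/deploy-managed-agent.sh pitch-agent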
```
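
To catch a missing variable before deploying, a minimal preflight sketch follows. The `require_env` helper is hypothetical (not part of this repo), and it assumes the three variables above are the only ones the deploy needs; the deploy script may already run its own checks.

```bash
# Hypothetical helper (not in this repo): succeed only if every named
# variable is exported and non-empty; report each missing one on stderr.
require_env() {
  missing=0
  for name in "$@"; do
    # printenv sees only exported variables, i.e. what a child script inherits.
    if [ -z "$(printenv "$name")" ]; then
      echo "missing: $name" >&2
      missing=1
    fi
  done
  return "$missing"
}

# Assumption: these three variables are everything the deploy needs.
if require_env ANTHROPIC_API_KEY CAPIQ_MCP_URL DALOOPA_MCP_URL; then
  echo "env ok"
else
  echo "env incomplete"
fi
```

Using `printenv` also flags a variable that was assigned but never exported, which the deploy script would not see.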

## Steering events

See [`steering-examples.json`](./steering-examples.json).

## Security & handoffs

The work is split by task. The split is less about untrusted inputs (data comes from the CapIQ and Daloopa MCPs) and more about parallelism and artifact isolation. Exactly one worker, `deck-writer`, holds `Write`:

| Leaf | Tools | Connectors |
|---|---|---|
| `researcher` | `Read`, `Grep` | CapIQ, Daloopa (read-only) |
| `modeler` | `Read`, `Bash` (sandboxed) | CapIQ, Daloopa (read-only) |
| **`deck-writer`** (Write-holder) | `Read`, `Write`, `Edit` | None |
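
The single-writer rule is easy to check mechanically. A minimal sketch, assuming a hypothetical `leaf:tools` text encoding of the table (not the format the agent config actually uses) and a hypothetical `write_holders` helper:

```bash
# Hypothetical encoding of the table: one "leaf:comma-separated-tools" per line.
leaves='researcher:Read,Grep
modeler:Read,Bash
deck-writer:Read,Write,Edit'

# Hypothetical helper: print every leaf whose tool list contains Write.
write_holders() {
  printf '%s\n' "$1" | while IFS=: read -r leaf tools; do
    # Surrounding commas force a whole-name match on "Write".
    case ",$tools," in
      *,Write,*) echo "$leaf" ;;
    esac
  done
}

# An exact match fails for zero holders, several holders, or the wrong one.
if [ "$(write_holders "$leaves")" = "deck-writer" ]; then
  echo "ok: deck-writer is the only Write-holder"
else
  echo "error: unexpected set of Write-holders" >&2
fi
```

This only inspects declared tool names. `modeler` also holds `Bash`, so its isolation rests on the sandbox rather than on this check.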

The deck lands in `./out/pitch-<target>.pptx` (via `pptx-author`) and the model in `./out/model.xlsx` (via `xlsx-author`).
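
A downstream step might confirm both files exist before picking them up. A minimal sketch, where the `check_artifacts` helper and the target name `acme` are hypothetical:

```bash
# Hypothetical helper: verify the deck and the model both exist and are non-empty.
# Usage: check_artifacts <out-dir> <target>
check_artifacts() {
  out_dir=$1
  target=$2
  rc=0
  for f in "$out_dir/pitch-$target.pptx" "$out_dir/model.xlsx"; do
    # -s is true only for a file that exists with size greater than zero.
    if [ ! -s "$f" ]; then
      echo "missing or empty: $f" >&2
      rc=1
    fi
  done
  return "$rc"
}

# "acme" is a hypothetical target name.
check_artifacts ./out acme || echo "run incomplete"
```

Only the deck filename carries the target, so runs for different targets may need separate output directories to avoid overwriting `model.xlsx`.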

**Handoff:** to rebuild the model after a thesis change, the orchestrator emits a `handoff_request` for `model-builder`; `scripts/orchestrate.py` (or your workflow engine) routes that request as a new steering event. See the script for the allowlist and payload-validation pattern.
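
If you route handoffs from your own workflow engine, the general shape is: check the target against an allowlist, validate the payload, and only then emit an event. A minimal sketch, not the logic in `scripts/orchestrate.py`; the `route_handoff` helper, the 500-character cap, and the character set are this sketch's own choices.

```bash
# Example router: accept the handoff on success, reject otherwise.
# Usage: route_handoff <agent> <instruction>
route_handoff() {
  agent=$1
  instruction=$2

  # 1. Allowlist (model-builder is the handoff target named above).
  case "$agent" in
    model-builder) ;;
    *) echo "rejected: agent not allowlisted" >&2; return 1 ;;
  esac

  # 2. Payload must be non-empty and bounded (500 characters here).
  if [ -z "$instruction" ] || [ "${#instruction}" -gt 500 ]; then
    echo "rejected: bad payload length" >&2
    return 1
  fi

  # 3. Character set: excludes quotes, backslashes, and newlines.
  case "$instruction" in
    *[!A-Za-z0-9\ .,:%-]*) echo "rejected: disallowed character" >&2; return 1 ;;
  esac

  # Checks passed: emit the steering event here (see steering-examples.json).
  printf 'accepted: %s: %s\n' "$agent" "$instruction"
}

route_handoff model-builder "Rebuild the model after thesis change"
```

Rejecting by default means a handoff to any agent not named in the allowlist is dropped instead of forwarded.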
